---
title: Delete File
url: https://platform.claude.com/docs/en/api/files/delete
---

# Delete File

**DELETE** `/v1/files/{file_id}`

Deletes the file identified by `file_id`.

## Path parameters

- `file_id: string`

  ID of the file to delete.

## Headers

- `"anthropic-version": optional string`

  The version of the Claude API to use.

  See [versioning and version history](https://platform.claude.com/docs/en/api/versioning?sdk=http) for details.

- `"anthropic-workspace-id": optional string`

  Selects the Workspace for this request. The value is a Workspace ID (for example, `wrkspc_011CZkZaBF1tNoB5wlCeusgy`).

  Needed only for credentials that can act on more than one Workspace. A credential that belongs to a specific Workspace may omit the header; if the header is sent, its value must match that Workspace.
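
A script that may run with either kind of credential can send the Workspace header conditionally. The following is a minimal sketch: `files_headers` is a hypothetical helper, not part of any SDK, and it covers only the two headers listed above (authentication is left out).

```bash
# Hypothetical helper: prints one request header per line.
# $1 is an optional Workspace ID; leave it empty to omit the header.
files_headers() {
  printf 'anthropic-version: 2026-10-21\n'
  if [ -n "${1:-}" ]; then
    printf 'anthropic-workspace-id: %s\n' "$1"
  fi
}

# Prints both headers because a Workspace ID is given.
files_headers "wrkspc_011CZkZaBF1tNoB5wlCeusgy"
```

In curl 7.55.0 and later, `-H @-` reads one header per line from standard input, so the output can be piped straight into a `curl` command.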

## Returns

- `DeletedFile object`

  - `type: optional "file_deleted"`

    Deleted object type.

    For file deletion, this is always `"file_deleted"`.

    Default: `"file_deleted"`

  - `id: string`

    ID of the deleted file.
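
To confirm that a response describes the file you meant to delete, compare `id` with the requested ID and treat a missing `type` as its default. This is a sketch under the assumption that the body is a flat object like the one described above; `confirm_deleted` is a hypothetical helper.

```bash
# Hypothetical helper: reads a response body on stdin and succeeds only if it
# is a DeletedFile object for the file ID given as $1.
# Assumption: the body is flat JSON, so simple pattern matching is enough.
confirm_deleted() {
  body=$(cat)
  obj_id=$(printf '%s\n' "$body" |
    sed -n 's/.*"id"[[:space:]]*:[[:space:]]*"\([^"]*\)".*/\1/p')
  obj_type=$(printf '%s\n' "$body" |
    sed -n 's/.*"type"[[:space:]]*:[[:space:]]*"\([^"]*\)".*/\1/p')
  # "type" is optional, so fall back to its default when it is absent.
  [ "$obj_id" = "$1" ] && [ "${obj_type:-file_deleted}" = "file_deleted" ]
}

sample='{"id": "file_011CNha8iCJcU1wXNR6q4V8w", "type": "file_deleted"}'
if printf '%s' "$sample" | confirm_deleted "file_011CNha8iCJcU1wXNR6q4V8w"; then
  echo "deleted"
fi
```

The `sed` patterns keep the sketch dependency-free; a JSON parser such as `jq` is more robust in production scripts.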

## Errors

In addition to the codes listed here, any method can return the general [HTTP errors](https://platform.claude.com/docs/en/api/errors?sdk=http).

Each code below is the value of `error.details.error_code` in the response body.

- `claude_code_key_creator_not_member` (HTTP status 400)

  The API key belongs to the Claude Code workspace, and the user who created it is no longer a member of the organization or of that workspace.

- `cmek_key_disabled` (HTTP status 400)

  The workspace's customer-managed encryption key is disabled or revoked. Re-enable the key, then retry.

- `cmek_key_network_blocked` (HTTP status 400)

  The key management service's network access controls blocked the request to the workspace's customer-managed encryption key. The key itself may be healthy.

- `organization_on_hold` (HTTP status 400)

  Anthropic has disabled the organization for trust and safety reasons. An organization disabled for any other reason, such as billing, does not receive this code. When present, `appeal_url` is where the organization can appeal.
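
All four codes share HTTP status 400, so a client has to read `error.details.error_code` to tell them apart. One possible way to branch on the code is sketched here; `describe_error` is a hypothetical helper, and the sample body is trimmed to the documented field, so a real response may contain more.

```bash
# Hypothetical helper: reads an error body on stdin and prints a short hint.
describe_error() {
  code=$(sed -n 's/.*"error_code"[[:space:]]*:[[:space:]]*"\([^"]*\)".*/\1/p')
  case "$code" in
    claude_code_key_creator_not_member)
      echo "The key's creator is no longer a member." ;;
    cmek_key_disabled)
      echo "Re-enable the encryption key, then retry." ;;
    cmek_key_network_blocked)
      echo "Check the key management service's network access controls." ;;
    organization_on_hold)
      echo "Organization disabled; see appeal_url if present." ;;
    *)
      # No code, or one not listed for this endpoint.
      echo "See the general HTTP errors." ;;
  esac
}

# Trimmed, illustrative body containing only the documented path.
printf '%s\n' '{"error": {"details": {"error_code": "cmek_key_disabled"}}}' |
  describe_error
```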

## Example

```bash
# Requires FILE_ID and ANTHROPIC_API_KEY to be set.
curl "https://api.anthropic.com/v1/files/$FILE_ID" \
    -X DELETE \
    -H 'anthropic-version: 2026-10-21' \
    -H "Authorization: Bearer $ANTHROPIC_API_KEY"
```

### Response (200)

```json
{
  "id": "file_011CNha8iCJcU1wXNR6q4V8w",
  "type": "file_deleted"
}
```
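
By default, curl exits with status 0 even when the server returns an HTTP error such as 400, so a script needs to inspect the status code itself. A minimal sketch follows, reusing the URL and headers from the request above; `delete_file` is a hypothetical wrapper name.

```bash
# Hypothetical wrapper: deletes the file whose ID is $1.
# Prints the body to stdout on HTTP 200; otherwise prints it to stderr and fails.
delete_file() {
  # -w appends the HTTP status code on its own line after the body.
  response=$(curl -sS -w '\n%{http_code}' \
      "https://api.anthropic.com/v1/files/$1" \
      -X DELETE \
      -H 'anthropic-version: 2026-10-21' \
      -H "Authorization: Bearer $ANTHROPIC_API_KEY") || return 1
  http_status=$(printf '%s\n' "$response" | tail -n 1)
  http_body=$(printf '%s\n' "$response" | sed '$d')

  if [ "$http_status" = "200" ]; then
    printf '%s\n' "$http_body"
  else
    printf 'HTTP %s: %s\n' "$http_status" "$http_body" >&2
    return 1
  fi
}
```

Call it as `delete_file "$FILE_ID"`. Keeping the body on failure preserves `error.details.error_code` for diagnosis.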

## Example (Claude Platform on AWS)

```bash
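# Signs the request with AWS Signature Version 4 (--aws-sigv4 needs curl 7.75.0 or later).
# The x-amz-security-token header carries the session token for temporary credentials.
curl "https://aws-external-anthropic.$AWS_REGION.api.aws/v1/files/$FILE_ID" \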
    -X DELETE \
    -H 'anthropic-version: 2026-10-21' \
    --aws-sigv4 "aws:amz:$AWS_REGION:aws-external-anthropic" \
    --user "$AWS_ACCESS_KEY_ID:$AWS_SECRET_ACCESS_KEY" \
    -H "x-amz-security-token: $AWS_SESSION_TOKEN" \
    -H "anthropic-workspace-id: $ANTHROPIC_AWS_WORKSPACE_ID"
```

## Example (Google Cloud, Anthropic managed)

```bash
# Authenticates with an access token from Application Default Credentials.
curl "https://claude.googleapis.com/v1/projects/$ANTHROPIC_GOOGLE_CLOUD_PROJECT/locations/global/workspaces/$ANTHROPIC_GOOGLE_CLOUD_WORKSPACE_ID/invoke/v1/files/$FILE_ID" \
    -X DELETE \
    -H 'anthropic-version: 2026-10-21' \
    -H "Authorization: Bearer $(gcloud auth application-default print-access-token)"
```

## Example (Microsoft Foundry)

```bash
# Authenticates with the Foundry API key in the api-key header.
curl "https://$ANTHROPIC_FOUNDRY_RESOURCE.services.ai.azure.com/anthropic/v1/files/$FILE_ID" \
    -X DELETE \
    -H 'anthropic-version: 2026-10-21' \
    -H "api-key: $ANTHROPIC_FOUNDRY_API_KEY"
```
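
All four example URLs end in the same `/v1/files/{file_id}` path and differ only in the base that precedes it. A script that targets more than one platform could select the base as sketched here. The `file_url` helper and its platform labels (`anthropic`, `aws`, `gcp`, `foundry`) are hypothetical; the URLs and environment variables come from the examples above.

```bash
# Hypothetical helper: prints the delete URL for platform $1 and file ID $2.
# The platform labels are illustrative, not values defined by the API.
file_url() {
  case "$1" in
    anthropic)
      base="https://api.anthropic.com" ;;
    aws)
      base="https://aws-external-anthropic.$AWS_REGION.api.aws" ;;
    gcp)
      base="https://claude.googleapis.com/v1/projects/$ANTHROPIC_GOOGLE_CLOUD_PROJECT/locations/global/workspaces/$ANTHROPIC_GOOGLE_CLOUD_WORKSPACE_ID/invoke" ;;
    foundry)
      base="https://$ANTHROPIC_FOUNDRY_RESOURCE.services.ai.azure.com/anthropic" ;;
    *)
      echo "unknown platform: $1" >&2
      return 1 ;;
  esac
  # The path suffix is the same on every platform.
  printf '%s/v1/files/%s\n' "$base" "$2"
}

file_url anthropic "file_011CNha8iCJcU1wXNR6q4V8w"
```

The helper builds only the URL; each platform still needs the authentication shown in its own example.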