---
title: Download File
url: https://platform.claude.com/docs/en/api/files/download
---

# Download File

**GET** `/v1/files/{file_id}/content`

Download the contents of a file by its ID.

## Path parameters

- `file_id: string`

  ID of the File to download.

## Headers

- `"anthropic-version": optional string`

  The version of the Claude API you want to use.

  Read more about [versioning and our version history](https://platform.claude.com/docs/en/api/versioning?sdk=http).

- `"anthropic-workspace-id": optional string`

  Optional header to select the Workspace for this request. The value is a Workspace ID (for example, `wrkspc_011CZkZaBF1tNoB5wlCeusgy`).

  Only needed for credentials that can act on more than one Workspace. A credential that belongs to a specific Workspace may omit it; if sent, it must match that Workspace.
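
One way to handle these headers is a small wrapper that sends `anthropic-workspace-id` only when a Workspace is selected. This is a minimal sketch: the `claude_curl` function and the `ANTHROPIC_WORKSPACE_ID` variable are hypothetical names, while the version value and the `Authorization` header are copied from the examples on this page.

```bash
# Hypothetical wrapper: runs curl with the version and auth headers attached.
# Assumes ANTHROPIC_API_KEY is set. ANTHROPIC_WORKSPACE_ID is a hypothetical,
# optional variable that holds a Workspace ID.
claude_curl() {
  # Prepend the workspace header only when a Workspace ID was provided.
  if [ -n "${ANTHROPIC_WORKSPACE_ID:-}" ]; then
    set -- -H "anthropic-workspace-id: $ANTHROPIC_WORKSPACE_ID" "$@"
  fi
  curl -H 'anthropic-version: 2026-10-21' \
      -H "Authorization: Bearer $ANTHROPIC_API_KEY" \
      "$@"
}
```

Any extra arguments pass straight through to curl, for example `claude_curl --output out.bin "https://api.anthropic.com/v1/files/$FILE_ID/content"` (where `out.bin` is a placeholder path). Leaving the variable unset suits a credential that belongs to a single Workspace.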

## Errors

Like any method, this endpoint can also return the general [HTTP errors](https://platform.claude.com/docs/en/api/errors?sdk=http).

Each code below is the value of `error.details.error_code` in the response body.

- `claude_code_key_creator_not_member` (HTTP status 400)

  The API key belongs to the Claude Code workspace, and the user who created it is no longer a member of the organization or of that workspace.

- `cmek_key_disabled` (HTTP status 400)

  The workspace's customer-managed encryption key is disabled or revoked. Re-enable the key, then retry.

- `cmek_key_network_blocked` (HTTP status 400)

  The key management service's network access controls blocked the request to the workspace's customer-managed encryption key. The key itself may be healthy.

- `file_not_downloadable` (HTTP status 400)

  The file has `downloadable: false`. Only files generated by a tool, such as the code execution tool, can be downloaded.

- `organization_on_hold` (HTTP status 400)

  Anthropic has disabled the organization for trust and safety reasons. An organization disabled for any other reason, such as billing, does not get this code. `appeal_url`, when present, is where the organization can appeal.

- `file_expired` (HTTP status 404)

  The file's `expires_at` has passed, so its content is no longer available.
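
Because five of these codes share HTTP status 400, a client may want to branch on `error.details.error_code` rather than on the status alone. The sketch below shows one way to do that. The `explain_download_error` function, its messages, and the trimmed sample body are hypothetical, and the `sed` extraction assumes `error_code` appears as a plain string on the same line as its key.

```bash
# Hypothetical helper: reads an error response body on stdin and prints a hint.
explain_download_error() {
  local code
  # Assumption: "error_code" and its string value sit on a single line.
  code=$(sed -n 's/.*"error_code"[[:space:]]*:[[:space:]]*"\([a-z_]*\)".*/\1/p' | head -n 1)
  case "$code" in
    claude_code_key_creator_not_member)
      echo "the key's creator is no longer a member" ;;
    cmek_key_disabled)
      echo "re-enable the encryption key, then retry" ;;
    cmek_key_network_blocked)
      echo "check the key management service's network access controls" ;;
    file_not_downloadable)
      echo "only tool-generated files can be downloaded" ;;
    organization_on_hold)
      echo "organization is on hold; see appeal_url if present" ;;
    file_expired)
      echo "the file has expired" ;;
    *)
      # No listed code matched: fall back to the general HTTP errors.
      echo "see the general HTTP errors" ;;
  esac
}

# Hypothetical body trimmed to the one field the helper reads.
echo '{"error":{"details":{"error_code":"file_expired"}}}' | explain_download_error
# prints "the file has expired"
```

Where `jq` is available, `jq -r '.error.details.error_code // empty'` is a more robust replacement for the `sed` pipeline, since it parses the JSON instead of pattern-matching it.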

## Example

```bash
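# Save the response body to disk; "downloaded_file" is a placeholder path.
curl "https://api.anthropic.com/v1/files/$FILE_ID/content" \
    -H 'anthropic-version: 2026-10-21' \
    -H "Authorization: Bearer $ANTHROPIC_API_KEY" \
    --output downloaded_file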
```
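
By default, curl treats an error response like any other body, so a failed request could leave error JSON where the file's content was expected. A minimal sketch that guards against this, assuming a successful download returns HTTP status 200 and using a hypothetical `save_file` function:

```bash
# Hypothetical helper: save_file FILE_ID DEST
# Assumes ANTHROPIC_API_KEY is set and that success is HTTP status 200.
save_file() {
  local file_id="$1" dest="$2" tmp http_status
  tmp=$(mktemp) || return 1
  # The body goes to the temporary file; stdout carries only the status code.
  http_status=$(curl --silent --show-error \
      --output "$tmp" --write-out '%{http_code}' \
      -H 'anthropic-version: 2026-10-21' \
      -H "Authorization: Bearer $ANTHROPIC_API_KEY" \
      "https://api.anthropic.com/v1/files/$file_id/content") || { rm -f "$tmp"; return 1; }
  if [ "$http_status" = 200 ]; then
    mv "$tmp" "$dest"
  else
    # Show the error body on stderr and leave DEST untouched.
    cat "$tmp" >&2
    rm -f "$tmp"
    return 1
  fi
}
```

Calling `save_file "$FILE_ID" result.bin` (with `result.bin` as a placeholder path) writes the destination only on success and returns a nonzero exit status otherwise.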

## Example (Claude Platform on AWS)

```bash
# Sign the request with AWS SigV4; the session token header is for temporary credentials.
# "downloaded_file" is a placeholder path.
curl "https://aws-external-anthropic.$AWS_REGION.api.aws/v1/files/$FILE_ID/content" \
    -H 'anthropic-version: 2026-10-21' \
    --aws-sigv4 "aws:amz:$AWS_REGION:aws-external-anthropic" \
    --user "$AWS_ACCESS_KEY_ID:$AWS_SECRET_ACCESS_KEY" \
    -H "x-amz-security-token: $AWS_SESSION_TOKEN" \
    -H "anthropic-workspace-id: $ANTHROPIC_AWS_WORKSPACE_ID" \
    --output downloaded_file
```

## Example (Google Cloud, Anthropic managed)

```bash
# Authenticate with an Application Default Credentials access token.
# "downloaded_file" is a placeholder path.
curl "https://claude.googleapis.com/v1/projects/$ANTHROPIC_GOOGLE_CLOUD_PROJECT/locations/global/workspaces/$ANTHROPIC_GOOGLE_CLOUD_WORKSPACE_ID/invoke/v1/files/$FILE_ID/content" \
    -H 'anthropic-version: 2026-10-21' \
    -H "Authorization: Bearer $(gcloud auth application-default print-access-token)" \
    --output downloaded_file
```

## Example (Microsoft Foundry)

```bash
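# Authenticate with the Foundry API key; "downloaded_file" is a placeholder path.
curl "https://$ANTHROPIC_FOUNDRY_RESOURCE.services.ai.azure.com/anthropic/v1/files/$FILE_ID/content" \
    -H 'anthropic-version: 2026-10-21' \
    -H "api-key: $ANTHROPIC_FOUNDRY_API_KEY" \
    --output downloaded_file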
```