---
title: Get File Metadata
url: https://platform.claude.com/docs/en/api/files/retrieve_metadata
---

# Get File Metadata

**GET** `/v1/files/{file_id}`

Retrieves the metadata for a single file, identified by its ID.

## Path parameters

- `file_id: string`

  ID of the file whose metadata you want to retrieve.

## Headers

- `"anthropic-version": optional string`

  The version of the Claude API you want to use.

  Read more about [versioning and our version history](https://platform.claude.com/docs/en/api/versioning?sdk=http).

- `"anthropic-workspace-id": optional string`

  Optional header to select the Workspace for this request. The value is a Workspace ID (for example, `wrkspc_011CZkZaBF1tNoB5wlCeusgy`).

  Only needed for credentials that can act on more than one Workspace. Requests made with a credential that belongs to a specific Workspace may omit the header; if it is sent, its value must match that Workspace.
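
A minimal sketch of how a script might send `anthropic-workspace-id` only when it has a Workspace ID to send. The function name `get_file_metadata` and its arguments are hypothetical; the URL, version value, and authorization header are taken from the Example section of this page.

```bash
# Hypothetical helper. Usage: get_file_metadata FILE_ID [WORKSPACE_ID]
get_file_metadata() {
  local file_id="$1" workspace_id="${2:-}"

  # Reuse the positional parameters as the list of curl header arguments.
  set -- -H 'anthropic-version: 2026-10-21' \
         -H "Authorization: Bearer $ANTHROPIC_API_KEY"

  # Add the Workspace header only when a Workspace ID was given.
  if [ -n "$workspace_id" ]; then
    set -- "$@" -H "anthropic-workspace-id: $workspace_id"
  fi

  # -sS hides the progress meter but still prints curl's own errors.
  curl -sS "https://api.anthropic.com/v1/files/$file_id" "$@"
}
```

With a credential that can act on several Workspaces, call it as `get_file_metadata "$FILE_ID" wrkspc_011CZkZaBF1tNoB5wlCeusgy`. With a credential tied to one Workspace, `get_file_metadata "$FILE_ID"` is enough.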

## Returns

- `FileMetadata object`

  - `type: "file"`

    Object type.

    For files, this is always `"file"`.

  - `id: string`

    Unique object identifier.

    The format and length of IDs may change over time.

  - `created_at: string`

    RFC 3339 datetime string representing when the file was created.

    format: date-time

  - `filename: string`

    Original filename of the uploaded file.

    minLength: 1, maxLength: 500

  - `mime_type: string`

    MIME type of the file.

    minLength: 1, maxLength: 255

  - `size_bytes: number`

    Size of the file in bytes.

    minimum: 0

  - `downloadable: optional boolean`

    Whether the file can be downloaded.

    default: false

  - `expires_at: optional string or null`

    RFC 3339 datetime string representing when the file will expire and become unavailable for download, or `null` if the file does not expire. For files uploaded with `expires_in_seconds`, this is the upload time plus that many seconds.

    format: date-time
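
The `downloadable` and `expires_at` fields can be read together to estimate whether a download is worth attempting. This is a sketch: `can_download` is a hypothetical helper, and it relies on GNU `date -d` to parse RFC 3339 timestamps.

```bash
# Hypothetical helper. Usage: can_download DOWNLOADABLE EXPIRES_AT [NOW_EPOCH]
# Pass the string "null" for a field that is null.
can_download() {
  local downloadable="$1" expires_at="$2" now="${3:-$(date -u +%s)}"

  # `downloadable` defaults to false, so anything other than "true" fails.
  [ "$downloadable" = "true" ] || return 1

  # A null `expires_at` means the file does not expire.
  if [ "$expires_at" = "null" ]; then
    return 0
  fi

  # Assumes GNU date: compare the current time with the expiry in epoch seconds.
  [ "$now" -lt "$(date -u -d "$expires_at" +%s)" ]
}

if can_download false "2025-05-15T18:37:24.100435Z"; then
  echo "downloadable"
else
  echo "not downloadable"   # printed here, because `downloadable` is false
fi
```

If `jq` is available, `jq -r '.downloadable'` and `jq -r '.expires_at'` produce suitable arguments, since `jq -r` prints `null` for a null field. The result depends on the local clock, so treat it as a hint rather than a guarantee.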

## Errors

Like any method, this one can return the general [HTTP errors](https://platform.claude.com/docs/en/api/errors?sdk=http).

It can also return the codes below. Each code is the value of `error.details.error_code` in the response body.

- `claude_code_key_creator_not_member` (HTTP status 400)

  The API key belongs to the Claude Code workspace, and the user who created it is no longer a member of the organization or of that workspace.

- `cmek_key_disabled` (HTTP status 400)

  The workspace's customer-managed encryption key is disabled or revoked. Re-enable the key, then retry.

- `cmek_key_network_blocked` (HTTP status 400)

  The key management service's network access controls blocked the request to the workspace's customer-managed encryption key. The key itself may be healthy.

- `organization_on_hold` (HTTP status 400)

  Anthropic has disabled the organization for trust and safety reasons. An organization disabled for any other reason, such as billing, does not receive this code. `appeal_url`, when present, is the URL where the organization can appeal.
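
All four codes share HTTP status 400, so a client has to branch on `error.details.error_code` to tell them apart. One possible sketch follows; `describe_error` is a hypothetical helper, and the suggestions to switch keys or review network access controls are assumptions inferred from the descriptions above.

```bash
# Hypothetical helper: map an error code to a suggested next step.
describe_error() {
  case "$1" in
    claude_code_key_creator_not_member)
      # Assumption: a key created by a current member avoids this error.
      echo "Key creator is no longer a member; try a different API key." ;;
    cmek_key_disabled)
      echo "Re-enable the customer-managed encryption key, then retry." ;;
    cmek_key_network_blocked)
      # Assumption: the fix lies in the key management service's network rules.
      echo "Review the key management service's network access controls." ;;
    organization_on_hold)
      echo "Organization is on hold; appeal at appeal_url if present." ;;
    *)
      # Unknown or empty code: fall back to the general HTTP error handling.
      echo "See the general HTTP errors." ;;
  esac
}

describe_error cmek_key_disabled
# prints: Re-enable the customer-managed encryption key, then retry.
```

With the response body saved to a file (here a hypothetical `response.json`) and `jq` installed, the code can be passed in as `describe_error "$(jq -r '.error.details.error_code // empty' response.json)"`.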

## Example

```bash
# Requires FILE_ID and ANTHROPIC_API_KEY to be set in the environment.
curl "https://api.anthropic.com/v1/files/$FILE_ID" \
    -H 'anthropic-version: 2026-10-21' \
    -H "Authorization: Bearer $ANTHROPIC_API_KEY"
```

### Response (200)

```json
{
  "id": "file_011CNha8iCJcU1wXNR6q4V8w",
  "created_at": "2025-04-15T18:37:24.100435Z",
  "filename": "document.pdf",
  "mime_type": "application/pdf",
  "size_bytes": 102400,
  "type": "file",
  "downloadable": false,
  "expires_at": "2025-05-15T18:37:24.100435Z"
}
```
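
The timestamps in this response can illustrate the relationship between upload time and `expires_at`. The sketch below assumes GNU `date -d` and assumes that `created_at` matches the upload time; the variable names are illustrative.

```bash
created_at="2025-04-15T18:37:24.100435Z"
expires_at="2025-05-15T18:37:24.100435Z"

# Assumes GNU date. Convert both timestamps to epoch seconds and subtract.
# Assumption: created_at equals the upload time.
lifetime_seconds=$(( $(date -u -d "$expires_at" +%s) - $(date -u -d "$created_at" +%s) ))

echo "$lifetime_seconds"              # 2592000
echo $(( lifetime_seconds / 86400 ))  # 30 (days)
```

Under those assumptions, a file uploaded with `expires_in_seconds` set to 2592000 (30 days) would show this pair of timestamps.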

## Example (Claude Platform on AWS)

```bash
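# Signs the request with AWS Signature Version 4 (--aws-sigv4 needs curl 7.75.0 or later).
# x-amz-security-token carries the session token for temporary AWS credentials.
curl "https://aws-external-anthropic.${AWS_REGION}.api.aws/v1/files/${FILE_ID}" \
    -H 'anthropic-version: 2026-10-21' \
    --aws-sigv4 "aws:amz:${AWS_REGION}:aws-external-anthropic" \
    --user "${AWS_ACCESS_KEY_ID}:${AWS_SECRET_ACCESS_KEY}" \
    -H "x-amz-security-token: $AWS_SESSION_TOKEN" \
    -H "anthropic-workspace-id: $ANTHROPIC_AWS_WORKSPACE_ID"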
```

## Example (Google Cloud, Anthropic managed)

```bash
# Authenticates with an access token from Application Default Credentials.
curl "https://claude.googleapis.com/v1/projects/$ANTHROPIC_GOOGLE_CLOUD_PROJECT/locations/global/workspaces/$ANTHROPIC_GOOGLE_CLOUD_WORKSPACE_ID/invoke/v1/files/$FILE_ID" \
    -H 'anthropic-version: 2026-10-21' \
    -H "Authorization: Bearer $(gcloud auth application-default print-access-token)"
```

## Example (Microsoft Foundry)

```bash
# Authenticates with the Foundry API key, sent in the api-key header.
curl "https://${ANTHROPIC_FOUNDRY_RESOURCE}.services.ai.azure.com/anthropic/v1/files/${FILE_ID}" \
    -H 'anthropic-version: 2026-10-21' \
    -H "api-key: $ANTHROPIC_FOUNDRY_API_KEY"
```