---
title: List Files
url: https://platform.claude.com/docs/en/api/files/list
---

# List Files

**GET** `/v1/files`

Returns a paginated list of file metadata objects.

## Query parameters

- `"ids[]": optional array of string`

  Restrict the result set to Files whose `id` is in this list. Accepts at most 100 entries (after de-duplication) and is mutually exclusive with `page` and `limit`. When supplied, the response is always a single page (`next_page` is null). IDs that do not resolve to a visible File, including deleted Files, are silently omitted.

- `limit: optional number`

  Number of items to return per page.

  Defaults to `20`. Ranges from `1` to `1000`.

  default: 20, minimum: 1, maximum: 1000

- `page: optional string`

  Opaque page cursor returned in a prior list response's `next_page`. Prefixed with `page_`.
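
The `ids[]` rules above can be sketched as a small client-side wrapper. This is a minimal sketch: `list_files_by_ids` is a hypothetical helper name, and it assumes the array is sent by repeating the `ids[]` key once per ID and that IDs contain no whitespace or glob characters.

```bash
# Hypothetical helper: fetch metadata for specific file IDs.
list_files_by_ids() {
  local ids count id

  # De-duplicate first, because the 100-entry cap applies after de-duplication.
  ids=$(printf '%s\n' "$@" | sort -u)
  count=$(printf '%s\n' "$ids" | wc -l)
  if [ "$#" -eq 0 ] || [ "$count" -gt 100 ]; then
    echo "expected 1 to 100 unique file IDs" >&2
    return 1
  fi

  # Assumption: one repeated ids[] key per ID (brackets percent-encoded).
  # Assumption: IDs contain no whitespace or glob characters.
  set --
  for id in $ids; do
    set -- "$@" --data-urlencode "ids%5B%5D=$id"
  done

  # -G moves the data into the query string. `page` and `limit` are not sent
  # because they are mutually exclusive with ids[].
  curl -sS -G https://api.anthropic.com/v1/files "$@" \
      -H 'anthropic-version: 2026-10-21' \
      -H "Authorization: Bearer $ANTHROPIC_API_KEY"
}
```

For example, `list_files_by_ids file_011CNha8iCJcU1wXNR6q4V8w` requests a single file. Because unresolved IDs are omitted rather than reported, compare the returned `id` values against the requested ones to detect missing files.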

## Headers

- `"anthropic-version": optional string`

  The version of the Claude API you want to use.

  Read more in the [versioning and version history](https://platform.claude.com/docs/en/api/versioning?sdk=http) documentation.

- `"anthropic-workspace-id": optional string`

  Selects the Workspace for this request. The value is a Workspace ID (for example, `wrkspc_011CZkZaBF1tNoB5wlCeusgy`).

  Only needed for credentials that can act on more than one Workspace. A credential that belongs to a specific Workspace may omit it; if sent, it must match that Workspace.
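
A script that runs with either kind of credential can send `anthropic-workspace-id` only when a Workspace ID is supplied. A minimal sketch, where `list_files_in_workspace` and its argument are hypothetical:

```bash
# Hypothetical helper: list files, optionally in a specific Workspace.
list_files_in_workspace() {
  local workspace_id="${1:-}"

  # Headers sent on every request.
  set -- -H 'anthropic-version: 2026-10-21' \
      -H "Authorization: Bearer $ANTHROPIC_API_KEY"

  # Add the Workspace header only when an ID was passed in.
  if [ -n "$workspace_id" ]; then
    set -- "$@" -H "anthropic-workspace-id: $workspace_id"
  fi

  curl -sS https://api.anthropic.com/v1/files "$@"
}
```

Call `list_files_in_workspace wrkspc_011CZkZaBF1tNoB5wlCeusgy` with a multi-Workspace credential, or call it with no argument when the credential already belongs to one Workspace.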

## Returns

- `data: array of FileMetadata`

  List of file metadata objects.

  - `type: "file"`

    Object type.

    For files, this is always `"file"`.

  - `id: string`

    Unique object identifier.

    The format and length of IDs may change over time.

  - `created_at: string`

    RFC 3339 datetime string representing when the file was created.

    format: date-time

  - `filename: string`

    Original filename of the uploaded file.

    minLength: 1, maxLength: 500

  - `mime_type: string`

    MIME type of the file.

    minLength: 1, maxLength: 255

  - `size_bytes: number`

    Size of the file in bytes.

    minimum: 0

  - `downloadable: optional boolean`

    Whether the file can be downloaded.

    default: false

  - `expires_at: optional string or null`

    RFC 3339 datetime string representing when the file expires and becomes unavailable for download. Null if the file does not expire. For files uploaded with `expires_in_seconds`, this is the upload time plus that many seconds.

    format: date-time

- `next_page: optional string or null`

  Opaque cursor for the next page. Pass it as the `page` query parameter (`?page=`) to fetch that page. Null when there are no more results.
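
To walk every page, feed each `next_page` value back as `page` and stop when it is null or absent. A minimal sketch: `list_all_files` is a hypothetical helper name, and the `sed` extraction assumes the `next_page` key and its value appear on the same line of the response body.

```bash
# Hypothetical helper: print the JSON body of every page, in order.
list_all_files() {
  local limit="${1:-1000}" page="" body

  while :; do
    set -- --data-urlencode "limit=$limit"
    # The first request has no cursor; later requests pass the previous one.
    if [ -n "$page" ]; then
      set -- "$@" --data-urlencode "page=$page"
    fi

    # --fail makes curl exit non-zero on HTTP errors, which ends the loop.
    body=$(curl -sS --fail -G https://api.anthropic.com/v1/files "$@" \
        -H 'anthropic-version: 2026-10-21' \
        -H "Authorization: Bearer $ANTHROPIC_API_KEY") || return 1
    printf '%s\n' "$body"

    # Assumption: key and value share a line. A null or missing cursor
    # does not match the pattern, so `page` becomes empty.
    page=$(printf '%s\n' "$body" |
        sed -n 's/.*"next_page"[[:space:]]*:[[:space:]]*"\([^"]*\)".*/\1/p')
    [ -n "$page" ] || break
  done
}
```

The cursor is passed back unchanged because it is opaque. If `jq` is available, `jq -r '.next_page // empty'` is a sturdier way to read it than `sed`.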

## Errors

Any method can also return the general [HTTP errors](https://platform.claude.com/docs/en/api/errors?sdk=http).

Each code below is the value of `error.details.error_code` in the response body.

- `claude_code_key_creator_not_member` (HTTP status 400)

  The API key belongs to the Claude Code workspace, and the user who created it is no longer a member of the organization or of that workspace.

- `cmek_key_disabled` (HTTP status 400)

  The workspace's customer-managed encryption key is disabled or revoked. Re-enable the key, then retry.

- `cmek_key_network_blocked` (HTTP status 400)

  The key management service's network access controls blocked the request to the workspace's customer-managed encryption key. The key itself may be healthy.

- `organization_on_hold` (HTTP status 400)

  Anthropic has disabled the organization for trust and safety reasons. An organization disabled for any other reason, such as billing, does not get this code. `appeal_url`, when present, is where the organization can appeal.
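
All four codes share HTTP status 400, so a client has to branch on `error_code` rather than on the status. A minimal sketch: `explain_files_error` is a hypothetical helper name, its messages are illustrative paraphrases of the descriptions above, and the `sed` extraction assumes the `error_code` key and its value appear once, on the same line.

```bash
# Hypothetical helper: map an error response body to a short explanation.
explain_files_error() {
  local code

  # Assumption: error_code appears once, with key and value on one line.
  code=$(printf '%s\n' "$1" |
      sed -n 's/.*"error_code"[[:space:]]*:[[:space:]]*"\([^"]*\)".*/\1/p')

  # The messages are illustrative, not API output.
  case "$code" in
    claude_code_key_creator_not_member)
      echo "key creator is no longer a member" ;;
    cmek_key_disabled)
      echo "re-enable the encryption key, then retry" ;;
    cmek_key_network_blocked)
      echo "check the key service's network access controls" ;;
    organization_on_hold)
      echo "organization disabled; see appeal_url if present" ;;
    *)
      echo "see the general HTTP errors" ;;
  esac
}
```

Pass it the raw response body. Omit curl's `--fail` flag on that request, since `--fail` discards the body of an error response.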

## Example

```bash
curl https://api.anthropic.com/v1/files \
    -H 'anthropic-version: 2026-10-21' \
    -H "Authorization: Bearer $ANTHROPIC_API_KEY"
```

### Response (200)

```json
{
  "data": [
    {
      "id": "file_011CNha8iCJcU1wXNR6q4V8w",
      "created_at": "2025-04-15T18:37:24.100435Z",
      "filename": "document.pdf",
      "mime_type": "application/pdf",
      "size_bytes": 102400,
      "type": "file",
      "downloadable": false,
      "expires_at": "2025-05-15T18:37:24.100435Z"
    }
  ],
  "next_page": "next_page"
}
```
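
The sample timestamps show how `expires_at` relates to `expires_in_seconds`. A minimal sketch, assuming GNU `date`, that `created_at` equals the upload time, and that the sample file was uploaded with `expires_in_seconds`; `retention_seconds` is a hypothetical helper name.

```bash
# Hypothetical helper: whole seconds between created_at and expires_at.
# Assumption: GNU date, whose -d option parses these RFC 3339 timestamps.
retention_seconds() {
  local created expires
  created=$(date -u -d "$1" +%s) || return 1
  expires=$(date -u -d "$2" +%s) || return 1
  echo $((expires - created))
}

# Assumption: created_at is the upload time.
retention_seconds "2025-04-15T18:37:24.100435Z" "2025-05-15T18:37:24.100435Z"
# prints 2592000 (30 days x 86400 seconds)
```

Under those assumptions, the sample corresponds to an `expires_in_seconds` value of 2592000. Skip the calculation when `expires_at` is null or absent.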

## Example (Claude Platform on AWS)

```bash
curl "https://aws-external-anthropic.$AWS_REGION.api.aws/v1/files" \
    -H 'anthropic-version: 2026-10-21' \
    --aws-sigv4 "aws:amz:$AWS_REGION:aws-external-anthropic" \
    --user "$AWS_ACCESS_KEY_ID:$AWS_SECRET_ACCESS_KEY" \
    -H "x-amz-security-token: $AWS_SESSION_TOKEN" \
    -H "anthropic-workspace-id: $ANTHROPIC_AWS_WORKSPACE_ID"
```

## Example (Google Cloud, Anthropic managed)

```bash
curl "https://claude.googleapis.com/v1/projects/$ANTHROPIC_GOOGLE_CLOUD_PROJECT/locations/global/workspaces/$ANTHROPIC_GOOGLE_CLOUD_WORKSPACE_ID/invoke/v1/files" \
    -H 'anthropic-version: 2026-10-21' \
    -H "Authorization: Bearer $(gcloud auth application-default print-access-token)"
```

## Example (Microsoft Foundry)

```bash
curl "https://$ANTHROPIC_FOUNDRY_RESOURCE.services.ai.azure.com/anthropic/v1/files" \
    -H 'anthropic-version: 2026-10-21' \
    -H "api-key: $ANTHROPIC_FOUNDRY_API_KEY"
```