---
title: Upload File
url: https://platform.claude.com/docs/en/api/files/upload
---

# Upload File

**POST** `/v1/files`

Uploads a file and returns its metadata as a `FileMetadata` object.

## Headers

- `"anthropic-version": optional string`

  The version of the Claude API you want to use.

  For details, see [versioning and version history](https://platform.claude.com/docs/en/api/versioning?sdk=http).

- `"anthropic-workspace-id": optional string`

  Selects the Workspace for this request. The value is a Workspace ID (for example, `wrkspc_011CZkZaBF1tNoB5wlCeusgy`).

  This header is needed only for credentials that can act on more than one Workspace. A credential that belongs to a specific Workspace may omit it; if the header is sent, it must match that Workspace.
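A minimal sketch of sending `anthropic-workspace-id` only when a Workspace ID is supplied. The function name `upload_to_workspace` is hypothetical; the URL, version, and `Authorization` header are taken from the example on this page, and `ANTHROPIC_API_KEY` is assumed to be set.

```bash
# Hypothetical helper: upload_to_workspace FILE [WORKSPACE_ID]
# Assumes ANTHROPIC_API_KEY is set in the environment.
upload_to_workspace() {
  # ${2:+...} expands to the extra header only when $2 is set and non-empty.
  curl https://api.anthropic.com/v1/files \
      -H 'anthropic-version: 2026-10-21' \
      -H "Authorization: Bearer $ANTHROPIC_API_KEY" \
      ${2:+-H "anthropic-workspace-id: $2"} \
      -F "file=@$1"
}
```

For example, `upload_to_workspace document.pdf wrkspc_011CZkZaBF1tNoB5wlCeusgy` sends the header, while `upload_to_workspace document.pdf` omits it. curl sets the `multipart/form-data` content type itself when `-F` is used.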

## Body parameters (form-data)

- `file: file`

  The file to upload. Only the final path component of the part's `filename` is kept (for example, `reports/document.pdf` becomes `document.pdf`). An absent or empty `filename` is replaced with `unnamed` plus the extension for the file's stored `mime_type`, when known.

  format: binary

- `expires_in_seconds: optional number`

  Seconds from upload until the file expires and its bytes become permanently unavailable. Must be between 3600 (one hour) and 7776000 (ninety days).

  minimum: 3600, maximum: 7776000
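The two body parameters can be combined as in the following sketch, which checks the documented range locally before uploading. The function name `upload_with_expiry` is hypothetical, restricting the value to whole seconds is an assumption, and `ANTHROPIC_API_KEY` is assumed to be set.

```bash
# Hypothetical helper: upload_with_expiry FILE SECONDS [FILENAME]
# Assumes ANTHROPIC_API_KEY is set in the environment.
upload_with_expiry() {
  # Assumption: only whole numbers of seconds are sent.
  case $2 in
    ''|*[!0-9]*)
      echo "expires_in_seconds must be a whole number" >&2
      return 1
      ;;
  esac

  # Documented range: 3600 (one hour) to 7776000 (ninety days), inclusive.
  if [ "$2" -lt 3600 ] || [ "$2" -gt 7776000 ]; then
    echo "expires_in_seconds must be between 3600 and 7776000" >&2
    return 1
  fi

  # ";filename=" sets the part's filename; it defaults to the file's base name.
  curl https://api.anthropic.com/v1/files \
      -H 'anthropic-version: 2026-10-21' \
      -H "Authorization: Bearer $ANTHROPIC_API_KEY" \
      -F "file=@$1;filename=${3:-$(basename "$1")}" \
      -F "expires_in_seconds=$2"
}
```

For example, `upload_with_expiry /tmp/scan.pdf 86400 document.pdf` uploads the file under the name `document.pdf` with a one-day lifetime. Paths or names that contain `;` or `,` need extra quoting inside curl's `-F` value, which this sketch does not handle.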

## Returns

- `FileMetadata object`

  - `type: "file"`

    Object type.

    For files, this is always `"file"`.

  - `id: string`

    Unique object identifier.

    The format and length of IDs may change over time.

  - `created_at: string`

    RFC 3339 datetime string representing when the file was created.

    format: date-time

  - `filename: string`

    Filename of the uploaded file, derived from the upload part's `filename` as described for the `file` parameter.

    minLength: 1, maxLength: 500

  - `mime_type: string`

    MIME type of the file.

    minLength: 1, maxLength: 255

  - `size_bytes: number`

    Size of the file in bytes.

    minimum: 0

  - `downloadable: optional boolean`

    Whether the file can be downloaded.

    default: false

  - `expires_at: optional string or null`

    RFC 3339 datetime string representing when the file will expire and become unavailable for download. Null if the file does not expire. For files uploaded with `expires_in_seconds`, this is the upload time plus that value.

    format: date-time
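Because `expires_at` is optional and nullable, a client has to handle both the dated and the undated case. The sketch below shows one way to do that. The function name `expiry_state` and its output labels are hypothetical, treating an absent field like `null` is an assumption, and GNU `date` (for `-d`) is assumed.

```bash
# Hypothetical helper: expiry_state EXPIRES_AT
# Prints "never", "expired", or "active". Requires GNU date.
expiry_state() {
  # Assumption: an absent expires_at is handled the same way as null.
  if [ -z "${1:-}" ] || [ "$1" = "null" ]; then
    echo "never"
    return 0
  fi

  # Compare Unix timestamps at whole-second precision.
  expires=$(date -u -d "$1" +%s) || return 1
  now=$(date -u +%s)
  if [ "$now" -ge "$expires" ]; then
    echo "expired"
  else
    echo "active"
  fi
}

expiry_state null  # prints "never"
```

The comparison uses the local clock, so the result is only approximate near the expiry time.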

## Errors

In addition to the codes listed in this section, this method, like any other, can return the general [HTTP errors](https://platform.claude.com/docs/en/api/errors?sdk=http).

Each code below is the value of `error.details.error_code` in the response body.

- `claude_code_key_creator_not_member` (HTTP status 400)

  The API key belongs to the Claude Code workspace, and the user who created it is no longer a member of the organization or of that workspace.

- `cmek_key_disabled` (HTTP status 400)

  The workspace's customer-managed encryption key is disabled or revoked. Re-enable the key, then retry.

- `cmek_key_network_blocked` (HTTP status 400)

  The key management service's network access controls blocked the request to the workspace's customer-managed encryption key. The key itself may be healthy.

- `organization_on_hold` (HTTP status 400)

  Anthropic has disabled the organization for trust and safety reasons. An organization disabled for any other reason, such as billing, does not get this code. `appeal_url`, when present, is where the organization can appeal.

- `storage_quota_exceeded` (HTTP status 400)

  The organization's file storage quota is exhausted. Delete files to free up space, then retry the upload.
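All of these codes share HTTP status 400, so a client needs `error_code` to tell them apart. A minimal sketch follows; the function name `describe_upload_error`, the message wording, and the trimmed sample body (only the `error.details.error_code` path) are assumptions for illustration.

```bash
# Hypothetical helper: reads an error response body on stdin and prints a hint.
describe_upload_error() {
  # Simplification: matches an "error_code" key by text rather than parsing JSON.
  code=$(sed -n 's/.*"error_code": *"\([^"]*\)".*/\1/p')

  case $code in
    claude_code_key_creator_not_member)
      echo "The key's creator is no longer a member of the organization or workspace." ;;
    cmek_key_disabled)
      echo "Re-enable the encryption key, then retry." ;;
    cmek_key_network_blocked)
      echo "Check the key management service's network access controls." ;;
    organization_on_hold)
      echo "The organization is disabled; see appeal_url if present." ;;
    storage_quota_exceeded)
      echo "Delete files to free up space, then retry." ;;
    *)
      echo "No upload-specific code; see the general HTTP errors." ;;
  esac
}

# Illustrative body, trimmed to the error.details.error_code path.
echo '{"error": {"details": {"error_code": "storage_quota_exceeded"}}}' |
  describe_upload_error  # prints "Delete files to free up space, then retry."
```

A JSON parser is more robust than text matching; with `jq`, the equivalent extraction is `jq -r '.error.details.error_code'`.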

## Example

```bash
# Requires ANTHROPIC_API_KEY; replace /path/to/file with the file to upload.
curl https://api.anthropic.com/v1/files \
    -H 'Content-Type: multipart/form-data' \
    -H 'anthropic-version: 2026-10-21' \
    -H "Authorization: Bearer $ANTHROPIC_API_KEY" \
    -F 'file=@/path/to/file'
```

### Response (200)

```json
{
  "id": "file_011CNha8iCJcU1wXNR6q4V8w",
  "created_at": "2025-04-15T18:37:24.100435Z",
  "filename": "document.pdf",
  "mime_type": "application/pdf",
  "size_bytes": 102400,
  "type": "file",
  "downloadable": false,
  "expires_at": "2025-05-15T18:37:24.100435Z"
}
```
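The sample response has a non-null `expires_at` even though the sample request does not send `expires_in_seconds`. Assuming the expiry came from that parameter and that `created_at` is the upload time, the value can be recovered by subtracting the two timestamps. This sketch assumes GNU `date`, and the variable name `lifetime` is illustrative.

```bash
# Timestamps copied from the sample response.
created_at='2025-04-15T18:37:24.100435Z'
expires_at='2025-05-15T18:37:24.100435Z'

# Assumption: expires_at = created_at + expires_in_seconds. Requires GNU date.
lifetime=$(( $(date -u -d "$expires_at" +%s) - $(date -u -d "$created_at" +%s) ))

echo "$lifetime"               # prints 2592000
echo "$(( lifetime / 86400 ))" # prints 30 (days)
```

A value of 2592000 seconds falls within the allowed range of 3600 to 7776000.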

## Example (Claude Platform on AWS)

```bash
# Requires AWS_REGION, ANTHROPIC_AWS_API_KEY, and ANTHROPIC_AWS_WORKSPACE_ID.
curl "https://aws-external-anthropic.$AWS_REGION.api.aws/v1/files" \
    -H 'Content-Type: multipart/form-data' \
    -H 'anthropic-version: 2026-10-21' \
    -H "Authorization: Bearer $ANTHROPIC_AWS_API_KEY" \
    -H "anthropic-workspace-id: $ANTHROPIC_AWS_WORKSPACE_ID" \
    -F 'file=@/path/to/file'
```

## Example (Google Cloud, Anthropic managed)

```bash
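# Requires ANTHROPIC_GOOGLE_CLOUD_PROJECT, ANTHROPIC_GOOGLE_CLOUD_WORKSPACE_ID,
# and gcloud Application Default Credentials for the access token.
curl "https://claude.googleapis.com/v1/projects/$ANTHROPIC_GOOGLE_CLOUD_PROJECT/locations/global/workspaces/$ANTHROPIC_GOOGLE_CLOUD_WORKSPACE_ID/invoke/v1/files" \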
    -H 'Content-Type: multipart/form-data' \
    -H 'anthropic-version: 2026-10-21' \
    -H "Authorization: Bearer $(gcloud auth application-default print-access-token)" \
    -F 'file=@/path/to/file'
```

## Example (Microsoft Foundry)

```bash
# Requires ANTHROPIC_FOUNDRY_RESOURCE and ANTHROPIC_FOUNDRY_API_KEY.
curl "https://$ANTHROPIC_FOUNDRY_RESOURCE.services.ai.azure.com/anthropic/v1/files" \
    -H 'Content-Type: multipart/form-data' \
    -H 'anthropic-version: 2026-10-21' \
    -H "api-key: $ANTHROPIC_FOUNDRY_API_KEY" \
    -F 'file=@/path/to/file'
```